BSD 3-Clause License

Copyright (c) 2014, Nathan LaFreniere and other [contributors](https://github.com/puruvj/neoqs/graphs/contributors). All rights reserved.

Redistribution and use in source and binary forms, with or without modification, are permitted provided that the following conditions are met:

1. Redistributions of source code must retain the above copyright notice, this list of conditions and the following disclaimer.

2. Redistributions in binary form must reproduce the above copyright notice, this list of conditions and the following disclaimer in the documentation and/or other materials provided with the distribution.

3. Neither the name of the copyright holder nor the names of its contributors may be used to endorse or promote products derived from this software without specific prior written permission.

THIS SOFTWARE IS PROVIDED BY THE COPYRIGHT HOLDERS AND CONTRIBUTORS "AS IS" AND ANY EXPRESS OR IMPLIED WARRANTIES, INCLUDING, BUT NOT LIMITED TO, THE IMPLIED WARRANTIES OF MERCHANTABILITY AND FITNESS FOR A PARTICULAR PURPOSE ARE DISCLAIMED. IN NO EVENT SHALL THE COPYRIGHT HOLDER OR CONTRIBUTORS BE LIABLE FOR ANY DIRECT, INDIRECT, INCIDENTAL, SPECIAL, EXEMPLARY, OR CONSEQUENTIAL DAMAGES (INCLUDING, BUT NOT LIMITED TO, PROCUREMENT OF SUBSTITUTE GOODS OR SERVICES; LOSS OF USE, DATA, OR PROFITS; OR BUSINESS INTERRUPTION) HOWEVER CAUSED AND ON ANY THEORY OF LIABILITY, WHETHER IN CONTRACT, STRICT LIABILITY, OR TORT (INCLUDING NEGLIGENCE OR OTHERWISE) ARISING IN ANY WAY OUT OF THE USE OF THIS SOFTWARE, EVEN IF ADVISED OF THE POSSIBILITY OF SUCH DAMAGE.
