# qs

This is a vendored version of [neoqs](https://github.com/PuruVJ/neoqs), a TypeScript rewrite of the [qs](https://github.com/ljharb/qs) query string library.
